Best practices and tips

The tips below are what separate "useful" from "I can't believe how much time this saves me." The people who get the most out of Claude Cowork aren't using a secret feature; they're front-loading context, being specific about what they want, and knowing when to stop and hand off.

Give Claude Cowork the context it needs up front. A good prompt names where to look, what to produce, and, where it matters, which time range to cover and what to ignore; a bad one makes Claude Cowork guess. Here are some examples of effective (and less effective) prompts:

Research and synthesis

  • Less effective: "Summarize what's happening with the pricing project."
  • Effective: "Read the docs in my Drive folder 'Pricing 2026' and the last two weeks of #pricing-wg in Slack. Summarize where we've landed on the enterprise tier debate and what's still open. Skip anything older than April 1."

Inbox and messaging

  • Less effective: "Find anything important in Slack."
  • Effective: "Check #eng-leads, #exec-staff, and any DMs from Priya or Marcus from the last 72 hours. Surface anything where I was @-mentioned, anything tagged urgent, and anything where a decision is pending on me. Ignore standups and bot posts."

Document creation

  • Less effective: "Draft a board update."
  • Effective: "Draft a Q2 board update using the template at /Templates/Board Update Q1.docx as the structure. Pull metrics from the 'Q2 KPIs' sheet in my Finance folder, and use the narrative from my last three weekly updates in /Updates/2026 for tone and recent context. One page, no jargon."

Calendar and meeting prep

  • Less effective: "Help me get ready for tomorrow."
  • Effective: "I have a 10am with the Acme Corp team tomorrow. Pull the meeting notes from our last two calls (in /Customers/Acme), the open feedback items tagged 'Acme' in the feedback hub, and any Slack threads from #acme-account in the past month. Give me a one-page brief: where we left off, what they're likely to ask, what I should push on."
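
The effective prompts above tend to share the same parts: sources, a time window, the ask, and anything to skip. Here is a minimal sketch of that pattern as a reusable template. The `Brief` class and its fields are hypothetical, not a Claude Cowork API; it only builds text you could paste in as a prompt.

```python
from dataclasses import dataclass, field


@dataclass
class Brief:
    """Hypothetical prompt checklist (not a Claude Cowork API)."""

    sources: list[str]  # where to look: folders, channels, files
    ask: str  # what you want back
    time_window: str = ""  # optional, e.g. "the last 72 hours"
    skip: list[str] = field(default_factory=list)  # optional noise to ignore

    def to_prompt(self) -> str:
        # A prompt with no sources forces guessing, so refuse to build one.
        if not self.sources:
            raise ValueError("name at least one source")
        scope = f" from {self.time_window}" if self.time_window else ""
        parts = [f"Check {', '.join(self.sources)}{scope}.", self.ask]
        if self.skip:
            parts.append(f"Ignore {' and '.join(self.skip)}.")
        return " ".join(parts)


# A shortened version of the inbox example above.
inbox = Brief(
    sources=["#eng-leads", "#exec-staff", "DMs from Priya or Marcus"],
    time_window="the last 72 hours",
    ask="Surface anything where a decision is pending on me.",
    skip=["standups", "bot posts"],
)
print(inbox.to_prompt())
```

You don't need code to do this. Running through the same four questions before you hit send gets you most of the way.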

Be specific about the output. State the format (markdown, docx, xlsx, pdf), length (one page, three bullets, a full brief), audience (your manager, an exec, your team), and tone. "Write a summary" is far weaker than "Write a one-page summary for our VP of Product that leads with the recommendation and keeps the background to a single paragraph." Check out our best practices for prompt engineering to learn more.
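
One way to make this a habit is to treat the four output details as required. This is a small sketch under that assumption; the `output_spec` helper, its wording, and the sample values are hypothetical.

```python
def output_spec(fmt: str, length: str, audience: str, tone: str) -> str:
    """Hypothetical helper: build a line describing the output you want."""
    fields = {"Format": fmt, "Length": length, "Audience": audience, "Tone": tone}

    # Report every blank detail at once rather than sending a vague request.
    missing = [name for name, value in fields.items() if not value.strip()]
    if missing:
        raise ValueError(f"unspecified: {', '.join(missing)}")

    return " ".join(f"{name}: {value}." for name, value in fields.items())


# Sample values are illustrative only.
spec = output_spec("docx", "one page", "VP of Product", "direct")
print("Write a summary. " + spec)
# Write a summary. Format: docx. Length: one page. Audience: VP of Product. Tone: direct.
```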

Iterate in place rather than starting over. If the first draft is 80% right, tell Claude Cowork what to change. It remembers the conversation and edits faster than it regenerates from scratch.

Know when to hand work off. Claude Cowork is best for work that draws on files and context across your tools. For production code across a repo, hand off to Claude Code; Claude Cowork will offer to launch a Claude Code session when it detects a coding task. For quick factual questions or conversational thinking, Claude.ai is the lighter-weight option.
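
That rule of thumb boils down to two questions. The sketch below is a hypothetical summary for your own decision, not how Claude Cowork detects coding tasks, and it assumes repo work takes priority when both answers are yes.

```python
def pick_tool(production_code_in_repo: bool, needs_files_across_tools: bool) -> str:
    """Hypothetical rule of thumb for choosing where to start a task."""
    # Assumption: repo work goes to Claude Code even if it also touches other files.
    if production_code_in_repo:
        return "Claude Code"
    if needs_files_across_tools:
        return "Claude Cowork"
    # Quick factual questions and conversational thinking.
    return "Claude.ai"


# A board update pulls from a template, a spreadsheet, and past updates.
print(pick_tool(production_code_in_repo=False, needs_files_across_tools=True))
# Claude Cowork
```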

Review before you ship. Claude Cowork accelerates your work; it doesn't replace your judgment. Read what it produces before sending, publishing, or acting on it, especially anything with numbers, names, citations, or financial implications.
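
For numbers in particular, a quick mechanical check can point you at what to reread first. This minimal sketch lists figures in a draft that don't appear verbatim in the source text. The `unverified_numbers` helper and the sample figures are made up for illustration, and it assumes both texts write numbers the same way.

```python
import re

# Matches figures such as $1,200,000, 42, or 3.5%; skips digits in labels like "Q2".
NUMBER = re.compile(r"(?<!\w)\$?\d+(?:,\d{3})*(?:\.\d+)?%?")


def unverified_numbers(draft: str, source: str) -> list[str]:
    """Hypothetical helper: figures in the draft that the source never states."""
    known = set(NUMBER.findall(source))
    return [figure for figure in NUMBER.findall(draft) if figure not in known]


# Made-up figures, for illustration only.
source = "Revenue: $1,200,000. Churn: 3.5%."
draft = "Revenue reached $1,200,000 in Q2 and churn fell to 3.2%."
print(unverified_numbers(draft, source))
# ['3.2%']
```

A check like this can't tell whether a matching number is attached to the right claim, and it will flag legitimate rounding or derived totals, so it supports a read-through rather than replacing one.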

Start with a real task, not a demo. The instinct to test Claude Cowork on something trivial is strong. Resist it. You'll learn more from one real task than from five toy ones.

Use skills early and often. Skills are pre-written playbooks for common deliverables and team workflows, and they materially improve output quality. If your team has a recurring workflow, consider building a custom skill for it.
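
As a rough starting point, this sketch turns the board update example into a skill folder. It assumes a skill is a folder containing a SKILL.md file with `name` and `description` in YAML front matter; confirm the format and how to install a skill in the current skills documentation. The `write_skill` helper and the `board-update` name are hypothetical.

```python
import json
import tempfile
from pathlib import Path


def write_skill(root: Path, name: str, description: str, steps: list[str]) -> Path:
    """Hypothetical helper: write <root>/<name>/SKILL.md and return its path."""
    folder = root / name
    folder.mkdir(parents=True, exist_ok=True)

    numbered = "\n".join(f"{i}. {step}" for i, step in enumerate(steps, start=1))
    # Assumed layout: YAML front matter, then instructions.
    # json.dumps quotes the description so a colon in it won't break the YAML.
    text = f"---\nname: {name}\ndescription: {json.dumps(description)}\n---\n\n{numbered}\n"

    path = folder / "SKILL.md"
    path.write_text(text, encoding="utf-8")
    return path


# Write to a temporary directory so nothing real is overwritten.
skill_path = write_skill(
    Path(tempfile.mkdtemp()),
    name="board-update",
    description="Use when drafting a quarterly board update.",
    steps=[
        "Use the previous quarter's board update as the structure.",
        "Pull metrics from the current quarter's KPI sheet.",
        "Keep it to one page, no jargon.",
    ],
)
print(skill_path.read_text(encoding="utf-8"))
```

The point is to write the context down once so nobody on the team has to retype it each quarter.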

Best practices and tips - Claude Cowork Product Guide | Claude by Anthropic