4 min read

Extending Claude Cowork with plugins

Out of the box, Claude Cowork can read your files, run code in a sandbox, browse the web, and connect to a growing list of apps through MCP connectors. Plugins go further: they bundle skills, subagents, and connectors into a single installable package built around a specific job.

A plugin is a pre-built toolkit for a role or workflow. Instead of wiring up connectors one at a time and re-explaining how your team works every session, you install a plugin and Claude knows the vocabulary, the steps, and the outputs your workflow expects.

What's inside a plugin

A plugin can include any combination of:

  • Skills: step-by-step playbooks Claude loads automatically when a task matches. A "contract review" skill might tell Claude which clauses to flag, what your standard fallback positions are, and how to format the redline.
  • Subagents: purpose-built assistants for specific kinds of work. Each runs in its own context window with a custom system prompt, specific tool access, and independent permissions.
  • Connectors: the MCP integrations the plugin depends on (Salesforce, Asana, Slack, internal tools), bundled so you don't have to hunt for them.
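
To make the "contract review" skill concrete, here is a minimal sketch that assembles the playbook as Markdown text. The render_skill helper is hypothetical, the name/description header is an assumed layout, and the clauses and fallback positions are placeholders you would replace with your own.

```python
# Hypothetical helper. Assumption: a skill is Markdown with a short
# name/description header followed by the instructions themselves.
def render_skill(name: str, description: str, sections: dict[str, list[str]]) -> str:
    """Return the skill text: a header, then one bulleted section per topic."""
    lines = ["---", f"name: {name}", f"description: {description}", "---"]
    for heading, items in sections.items():
        lines += ["", f"## {heading}"]
        lines += [f"- {item}" for item in items]
    return "\n".join(lines) + "\n"


# Placeholder content, for illustration only.
skill = render_skill(
    name="contract-review",
    description="Use when the user asks to review or redline a contract",
    sections={
        "Clauses to flag": ["Limitation of liability", "Auto-renewal"],
        "Fallback positions": ["Propose a mutual liability cap"],
        "Redline format": ["Quote the clause, then give the proposed edit"],
    },
)
print(skill)
```

The three sections mirror the three things the skill has to tell Claude: what to flag, what to fall back to, and how to format the result.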

When to reach for a plugin

Plugins earn their keep when your request depends on context specific to your org, such as your pipeline, your playbooks, your templates, or your customers. Good signals:

  • You keep re-explaining the same workflow to Claude every session.
  • The task touches several tools in sequence (pull from CRM, draft in Docs, send via Slack).
  • There's a "right way" your team does this thing, and you want Claude to follow it consistently.

For one-off questions or general knowledge ("what's MEDDIC?", "draft a cold email"), skip the plugin and just ask.

Installing a plugin

Browse available plugins in the Claude Cowork plugin marketplace, or wait for Claude to suggest one when it notices your request would benefit. Installation is a single click: approve the plugin, and you can then use its skills individually or chain them into a workflow. You can disable or remove a plugin at any time from settings.

Building your own plugins

If your team has a workflow that doesn't exist as a plugin yet, you can build one. A plugin is a folder that can include skill files (Markdown with instructions), slash commands, subagents for specialized tasks that need their own context and tool permissions, and a manifest listing any MCP servers the plugin depends on. Most teams start with a single skill for their most repetitive task and grow from there, adding a subagent when a job is big enough to warrant its own isolated context. Plugins can stay private to your org or be published to a marketplace for others to install.

A quick example

Say you run customer success and every renewal call follows the same prep ritual: pull the account from Salesforce, check recent Zendesk tickets, skim the last three Gong calls, and drop a briefing in a Google Doc.

Without a plugin, you explain that sequence to Claude every time. With a "Renewal prep" plugin installed, you type /prep-renewal Acme Corp and Claude runs the whole chain: the connectors are already wired up, the format is already defined, and the briefing lands in the right folder.
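
A plugin would typically describe that chain as instructions for Claude rather than as a script, but the order of steps is easy to see in code. This is a minimal sketch: prep_renewal and the four callables passed to it are hypothetical stand-ins for the Salesforce, Zendesk, Gong, and Google Docs connectors (not their real APIs), and the sample data is made up.

```python
from typing import Callable


# Hypothetical sketch: each callable stands in for one connector.
def prep_renewal(
    account_name: str,
    get_account: Callable[[str], str],        # stand-in for Salesforce
    get_tickets: Callable[[str], list[str]],  # stand-in for Zendesk
    get_calls: Callable[[str], list[str]],    # stand-in for Gong
    save_doc: Callable[[str, str], None],     # stand-in for Google Docs
) -> str:
    """Gather account context, format a briefing, save it, and return it."""
    account = get_account(account_name)
    tickets = get_tickets(account_name)
    # Assumption: calls are ordered oldest first, so the slice keeps the last three.
    calls = get_calls(account_name)[-3:]

    lines = [f"Account: {account}", "Recent tickets:"]
    lines += [f"- {ticket}" for ticket in tickets]
    lines.append("Last three calls:")
    lines += [f"- {call}" for call in calls]
    briefing = "\n".join(lines)

    save_doc(f"Renewal briefing: {account_name}", briefing)
    return briefing


# Placeholder data; a dict stands in for the destination folder.
folder: dict[str, str] = {}


def save_to_folder(title: str, body: str) -> None:
    folder[title] = body


briefing = prep_renewal(
    "Acme Corp",
    get_account=lambda name: f"{name} (sample record)",
    get_tickets=lambda name: ["sample ticket"],
    get_calls=lambda name: ["call 1", "call 2", "call 3", "call 4"],
    save_doc=save_to_folder,
)
print(briefing)
```

Only the account name changes between runs. The sequence, the briefing format, and the destination stay fixed, which is the part the plugin captures.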