Chapter 03

Getting started

Getting Claude Cowork running is a one-time setup, and the first session is where you see how it handles real work. This section covers what you need installed, how to connect your files and apps, what Claude does (and asks before doing) once a task is underway, how to set standing instructions, and a few starter prompts worth trying in your first ten minutes.

System requirements

  • Claude desktop app. Claude Cowork runs in the desktop app for macOS or Windows.
  • Paid Claude subscription. Claude Cowork is available on Pro, Max, Ultra, Team, and Enterprise plans.
  • Active internet connection throughout the session.

How to install

  1. Install the Claude desktop app.
  2. Sign in. If you're on a Team or Enterprise plan, your admin may need to enable Claude Cowork for your org. See the Claude Cowork IT admin guide.
  3. Switch into Claude Cowork mode from the desktop app.

Setting up your first task

Here are three things to do the first time you open Claude Cowork:

  1. Connect your apps. Authenticate the MCP connectors you use most, such as Slack, Gmail, Drive, Asana, and GitHub. Claude Cowork will also suggest a connector whenever a task implies one.
  2. Review the permissions model. You can change the permission mode for an individual chat or in your settings. Even in “Act without asking” mode, Claude Cowork asks for confirmation before sensitive actions like downloads, deletions, and sharing changes.
  3. [Optional] Grant folder access. Claude Cowork sees no files until you explicitly connect a folder. You'll be prompted the first time you ask it to work with files, and you can connect more later.
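
The folder rule in step 3 can be pictured as an allowlist that starts empty. Here is a minimal sketch of that mental model, not Claude Cowork's actual code. The FolderAccess class, its methods, and the paths are hypothetical.

```python
from pathlib import Path


class FolderAccess:
    """Hypothetical model of folder access, not Claude Cowork's real API."""

    def __init__(self):
        # Nothing is visible until a folder is explicitly connected.
        self._connected = []

    def connect(self, folder):
        # Store the resolved, absolute form of the folder path.
        self._connected.append(Path(folder).resolve())

    def can_see(self, file):
        # Resolving collapses ".." segments, so a path cannot step outside a folder.
        target = Path(file).resolve()
        return any(root == target or root in target.parents for root in self._connected)


# Hypothetical paths, for illustration only.
access = FolderAccess()
print(access.can_see("/work/reports/q1.pdf"))    # False: nothing connected yet
access.connect("/work/reports")
print(access.can_see("/work/reports/q1.pdf"))    # True: inside the connected folder
print(access.can_see("/work/payroll/may.xlsx"))  # False: sibling folder, not connected
```

Under this model, connecting the narrowest folder that holds what a task needs keeps everything else out of view.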

What to expect during a task

When Claude is working on something in Claude Cowork, you can watch it work or step away. It walks through what it's doing at each step and surfaces its reasoning so you can follow along. If it's heading in the wrong direction, you can jump in mid-task and course-correct. For complex work, it may spin up multiple sub-agents running in parallel.
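
Parallel sub-agents are roughly a fan-out and merge pattern: split the job into independent pieces, run them side by side, then combine the results. This is a rough sketch of that pattern only, using threads as a stand-in for sub-agents. The functions, file names, and text are hypothetical and do not reflect how Claude Cowork schedules its work.

```python
from concurrent.futures import ThreadPoolExecutor


def summarize(text):
    """Hypothetical stand-in for one sub-agent: keep only the first sentence."""
    return text.split(".")[0].strip() + "."


def build_brief(documents):
    """Fan out one piece of work per document, then merge the results."""
    # Assumption: threads play the role of sub-agents in this sketch.
    with ThreadPoolExecutor(max_workers=4) as pool:
        # map() runs the calls concurrently but yields results in input order.
        summaries = list(pool.map(summarize, documents.values()))
    return "\n".join(f"{name}: {line}" for name, line in zip(documents, summaries))


# Made-up documents, for illustration only.
docs = {
    "plan.pdf": "The launch moved to May. Details follow.",
    "risks.pdf": "One vendor is late. A fallback exists.",
}
print(build_brief(docs))
# plan.pdf: The launch moved to May.
# risks.pdf: One vendor is late.
```

The pattern pays off when the pieces don't depend on each other, as with a folder of separate documents.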

Two safeguards are worth knowing about. First, Claude requires your permission to delete files. Second, it has strong guidance to ask for explicit confirmation before solving captchas, making purchases or other financial transactions, handling sensitive data, or modifying system files.

Tasks can run for a while depending on their complexity. Monitor them if you want, or close the window and come back when Claude is done.
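
Taken together with the permissions model, these safeguards come down to one rule: sensitive actions call for confirmation even in “Act without asking” mode. Here is a minimal sketch of that rule, not Claude Cowork's implementation. The action labels and the function are hypothetical; only “Act without asking” and the kinds of sensitive action come from this chapter.

```python
# Hypothetical labels for the sensitive actions named in this chapter.
SENSITIVE_ACTIONS = frozenset({
    "download",
    "delete_file",
    "change_sharing",
    "solve_captcha",
    "financial_transaction",
    "handle_sensitive_data",
    "modify_system_file",
})


def needs_confirmation(action):
    """Return True if the user should be asked before the action runs."""
    # Sensitive actions call for confirmation even in "Act without asking" mode.
    return action in SENSITIVE_ACTIONS


print(needs_confirmation("read_file"))    # False
print(needs_confirmation("delete_file"))  # True
```

The sketch treats every sensitive action as a fixed check, which is a simplification: deletion requires your permission, while several of the other items are strong guidance that Claude follows.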

Global and folder instructions

You can give Claude standing instructions that apply to every Claude Cowork session. Use them to set your preferred tone and output format, or to give background on your role and team.

To set global instructions

  1. Go to Settings > Claude Cowork in the Claude desktop app.
  2. Click "Edit" next to Global instructions.
  3. Type your instructions and save.
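
For step 3, here is one possible set of global instructions covering role, tone, and output format. The role, team, and preferences are made up for illustration, and the labels are just one way to organize the text, not a required format.

```text
(Hypothetical example: replace with your own details.)

Role: I'm a product manager on a small platform team.
Tone: Direct and plain. Skip introductions and filler.
Format: Lead with a two-sentence summary, then details as short bullets.
When unsure: Ask me one clarifying question instead of guessing.
```

Because these apply to every session, keep them to preferences that hold no matter what you're working on.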

Folder instructions, which live in the Customize panel of the Claude desktop app, add project-specific context whenever you select a local folder. Claude can also update them on its own during a session as it learns more about how you work.
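
As a sketch of what project-specific context might look like, here are sample folder instructions. The project, subfolder names, and file-naming pattern are all hypothetical.

```text
(Hypothetical example: replace with your own project details.)

This folder holds the quarterly planning documents.
- Source material is in "inputs". Read it, but don't edit it.
- Save drafts to "drafts", named YYYY-MM-DD-topic.
- The current plan is the newest file in "final".
```

Since Claude can update folder instructions on its own, it's worth rereading them now and then.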

What to try in your first ten minutes

Pick one real task you were about to do yourself and hand it to Claude Cowork. Good starters:

  • Point it at a folder of PDFs and ask for a one-page brief.
  • Ask it to draft a status update from last week's messages in one Slack channel.
  • Give it a messy spreadsheet and ask it to clean the columns and produce a chart.
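
As one way to phrase the spreadsheet starter, the prompt below names the input, the cleanup you want, and the output you expect. The file and column names are hypothetical.

```text
(Hypothetical example: swap in your own file and column names.)

Open expenses.xlsx in the connected folder. Trim stray spaces, put the Date
column in YYYY-MM-DD format, and merge duplicate spellings in the Category
column. Save the result as a new file, leave the original unchanged, and add
a bar chart of total Amount by Category.
```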

Don't start with a toy prompt. One real task will teach you more about Claude Cowork's strengths, its weaknesses, and the context it needs than ten demos will.