8 min read

Popular use cases

In this section, we share seven of the most common ways knowledge workers use Cowork, from research synthesis and meeting prep to inbox triage and catching up after time away. Each follows the same shape: the situation, what to ask Cowork, what you'll get back, and tips to get better results. The named roles are illustrative, but the patterns generalize across a wide range of work.

Turning a messy folder of research into a synthesized brief

A competitive intelligence analyst at a mid-market SaaS company has spent three weeks collecting articles, PDFs, screenshots, and notes about the competitive landscape. She needs a two-page brief for the product leadership meeting tomorrow.

What to ask Claude Cowork

I've connected the ~/Research/competitive-landscape folder. Read everything in it, then write a two-page brief for our product leads covering: (1) the three most important trends, (2) what each competitor is doing differently, (3) where we have the biggest gaps, and (4) two recommendations. Cite the source file for each claim. Save as competitive-brief.md in the same folder.

What you'll get back

A structured markdown brief in the folder you specified, with inline citations tying each point back to a source file. Before starting, Claude Cowork will usually ask a clarifying question or two about audience, length, or which sources to prioritize.

Tips

Tell Claude Cowork who will read the brief and what decision it should support, not just the topic. Ask for citations from the start; adding them later means tracing every claim back to its source. If the folder is large, ask Claude Cowork to share its plan before diving in so you can correct course early.
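
One benefit of asking for citations up front is that you can spot-check them mechanically. Here is a minimal sketch, assuming you asked for citations in the form [source: filename]; that format, the missing_sources helper, and the sample file names are hypothetical, not Claude Cowork features.

```python
import re
import tempfile
from pathlib import Path

# Assumption: every citation in the brief looks like [source: filename].
CITATION = re.compile(r"\[source:\s*([^\]]+)\]")


def missing_sources(brief_text: str, folder: Path) -> list[str]:
    """Return cited file names that do not exist in the folder, sorted."""
    cited = {name.strip() for name in CITATION.findall(brief_text)}
    return sorted(name for name in cited if not (folder / name).is_file())


# Hypothetical demo: a temporary folder stands in for the research folder.
with tempfile.TemporaryDirectory() as tmp:
    research = Path(tmp)
    (research / "trends.pdf").touch()
    brief = "Claim one [source: trends.pdf]. Claim two [source: pricing-notes.md]."
    missing = missing_sources(brief, research)

print(missing)  # ['pricing-notes.md']
```

A check like this only confirms that each cited file exists. You still need to open the source to confirm it supports the claim.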

Preparing for a meeting using scattered context

A partnerships lead has a quarterly review with a customer in 90 minutes. The relevant context is spread across a Gmail thread, two Slack DMs, a co-edited Google Doc, and her notes from the last meeting.

What to ask Claude Cowork

I have a meeting at 2pm with Sarah Chen from Acme about the Q3 partnership review. Pull together: (1) the most recent thread with her in Gmail, (2) our last two Slack exchanges, (3) the shared doc titled "Acme partnership Q3," and (4) my calendar notes from our previous meeting. Give me a one-page prep doc with the three things I should go in knowing and the two open questions to raise.

What you'll get back

A prep doc that pulls together the relevant context from each source, with links back to the originals. Claude Cowork will tell you if it couldn't access a source (for example, if Gmail isn't connected yet).

Tips

Name the people, the topic, and the timebox. The more specific you are about the decision the meeting needs to reach, the more useful the synthesis. Asking for the "top three" rather than everything forces better prioritization.

Drafting a recurring report from source files

An engineering manager writes a weekly update every Friday. The content comes from the same places each time: an Asana board, a metrics CSV the data team publishes, and a blockers channel in Slack.

What to ask Claude Cowork

Draft this week's eng update in the format of ~/Reports/weekly-template.md. Pull shipped items from my Asana "Done this week" section, key metrics from the CSV at ~/Reports/metrics.csv, and blockers from the #eng-blockers Slack channel since Monday. Save as weekly-update-2026-04-10.md.

What you'll get back

A filled-in draft that matches your template's structure, grounded in the Asana items, metrics file, and Slack messages you pointed to.

Tips

Build the template once and reuse it every week. Use scheduled tasks to have Claude Cowork start the draft automatically every Friday morning so it's waiting for you.
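
A reusable template works because its structure stays fixed while the content changes each week. This minimal sketch shows the idea, assuming a template with one placeholder per section and a metrics CSV with metric and value columns. The placeholder names, helper functions, and sample data are hypothetical and do not describe how Claude Cowork fills a template internally.

```python
import csv
import io
from string import Template

# Assumption: the template has one placeholder per section.
TEMPLATE = Template("""Weekly update, $date

Shipped
$shipped

Key metrics
$metrics

Blockers
$blockers
""")


def bullets(items: list[str]) -> str:
    """Format items as a dash list, or '- None' when the list is empty."""
    return "\n".join(f"- {item}" for item in items) or "- None"


def draft_update(date: str, shipped: list[str], metrics_csv: str,
                 blockers: list[str]) -> str:
    # Assumption: the CSV has 'metric' and 'value' columns.
    rows = csv.DictReader(io.StringIO(metrics_csv))
    metrics = [f"{row['metric']}: {row['value']}" for row in rows]
    # substitute() raises KeyError if a placeholder has no value.
    return TEMPLATE.substitute(date=date, shipped=bullets(shipped),
                               metrics=bullets(metrics), blockers=bullets(blockers))


# Hypothetical sample inputs.
draft = draft_update("2026-04-10", ["Search fix"], "metric,value\nopen bugs,12\n", [])
print(draft)
```

Printing "None" for an empty section makes it clear that a quiet week had no blockers, rather than leaving readers to wonder whether the section was skipped.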

Inbox triage with context

A chief of staff returns from a long weekend to 120 unread emails. Some need immediate responses, some can wait, some can be archived, and a few need to be escalated.

What to ask Claude Cowork

Go through my unread Gmail from the last 72 hours. Categorize each thread as "needs a response today," "can wait a week," "FYI only," or "escalate to [exec]." For each "needs a response today" thread, draft a two-sentence reply in a separate file I can review before sending. Don't send anything; just draft.

What you'll get back

A triage summary plus a file of draft replies. Claude Cowork will never send email on your behalf without explicit confirmation on each send.

Tips

Give Claude Cowork a quick rundown of the people and projects that matter before it starts triaging. A line like "anything from the board or referencing a sales pipeline dashboard should escalate to me first" helps it sort signal from noise far more accurately than category rules alone. Without that context, Claude Cowork has to guess at importance from sender domains and subject lines, which works for obvious cases but can miss an important message with a routine-looking subject.
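
A toy rule-based sorter can illustrate why that context matters. This is a sketch only: the address, keywords, and triage function are hypothetical, and simple keyword matching stands in for the judgment Claude Cowork would apply. It shows how the same email lands in a different category once the board rule is known.

```python
# Hypothetical context, taken from a rundown like the one in the tip.
BOARD_SENDERS = {"chair@example.com"}
ESCALATE_TOPICS = ("sales pipeline dashboard",)


def triage(sender: str, subject: str, use_context: bool = True) -> str:
    text = subject.lower()
    # Context rules run first so they override the generic subject rules.
    if use_context and (sender.lower() in BOARD_SENDERS
                        or any(topic in text for topic in ESCALATE_TOPICS)):
        return "escalate"
    # Generic fallback: guess from assumed subject-line keywords alone.
    if "urgent" in text or "today" in text:
        return "needs a response today"
    if text.startswith("fyi"):
        return "FYI only"
    return "can wait a week"


print(triage("chair@example.com", "Quick thought", use_context=False))  # can wait a week
print(triage("chair@example.com", "Quick thought"))                     # escalate
```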

Building a project plan from a kickoff doc

A marketing ops lead just finished a website-redesign kickoff. The notes are messy, the scope is half-defined, and she needs a plan by tomorrow morning.

What to ask Claude Cowork

Read ~/Projects/website-redesign/kickoff-notes.md. Turn it into a project plan with milestones, task breakdown under each milestone, owners (use the names mentioned in the notes), a rough timeline assuming a six-week delivery, and a risks section. Output as both a markdown doc and a CSV.

What you'll get back

Two files: a readable plan for people and a structured CSV for your tracker. Claude Cowork will flag places where the kickoff notes were ambiguous rather than invent details.

Tips

Ask for the ambiguity list explicitly ("flag anything you had to guess"). Resolving five clarifying questions up front is faster than catching invented details later.
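
The CSV also lets you cross-check the plan against the constraints in your request: owners drawn from the notes and a six-week delivery. This is a minimal sketch, assuming the CSV has milestone, task, owner, and week columns; those column names, the flag_gaps helper, and the sample rows are hypothetical.

```python
import csv
import io

DELIVERY_WEEKS = 6  # the six-week delivery assumed in the request


def flag_gaps(plan_csv: str, names_in_notes: set[str]) -> list[str]:
    """List rows whose owner or week needs a follow-up question."""
    flags = []
    # Assumption: the columns are milestone, task, owner, week.
    for row in csv.DictReader(io.StringIO(plan_csv)):
        task, owner, week = row["task"], row["owner"].strip(), row["week"].strip()
        if owner not in names_in_notes:
            flags.append(f"{task}: owner '{owner}' is not named in the notes")
        if not week.isdigit() or not 1 <= int(week) <= DELIVERY_WEEKS:
            flags.append(f"{task}: week '{week}' is outside the timeline")
    return flags


# Hypothetical plan: one task has no owner, one runs past week six.
plan = """milestone,task,owner,week
Discovery,Audit current site,Dana,1
Build,Homepage copy,,3
Launch,Go live,Lee,8
"""
flags = flag_gaps(plan, {"Dana", "Lee"})
for flag in flags:
    print(flag)
```

Each flagged row becomes a question to settle before the plan goes into your tracker.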

Comparing options across documents

A finance analyst has five vendor proposals for a new analytics tool. She needs a head-to-head comparison and a short recommendation for her director.

What to ask Claude Cowork

In ~/Vendors/proposals there are five PDFs from different analytics vendors. Extract from each: price, implementation timeline, what's included, what's extra, SLAs, and references. Produce a comparison table as an .xlsx file and a short written recommendation explaining which two I should shortlist and why.

What you'll get back

A spreadsheet with one row per option and one column per criterion, plus a written rationale. Claude Cowork will note where a proposal was silent on a criterion rather than guessing.

Tips

Define your criteria up front. If you don't, Claude Cowork will pick reasonable ones, but they may not be the ones that matter to you.
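
A simple weighted sum suggests how much the choice of criteria can matter. In this sketch the vendors, scores, weights, and shortlist helper are all made up for illustration, and weighted scoring is one possible method rather than the one Claude Cowork necessarily uses.

```python
# Hypothetical scores from 1 to 5; None means the proposal was silent.
scores = {
    "Vendor A": {"price": 5, "timeline": 2, "sla": 3},
    "Vendor B": {"price": 2, "timeline": 5, "sla": 4},
    "Vendor C": {"price": 4, "timeline": 4, "sla": None},
}


def shortlist(weights: dict[str, int], top: int = 2) -> list[str]:
    """Rank vendors by weighted sum and return the top few."""
    def total(vendor: str) -> int:
        # Assumption: a silent criterion earns 0 instead of a guessed score.
        return sum(w * (scores[vendor][c] or 0) for c, w in weights.items())
    return sorted(scores, key=total, reverse=True)[:top]


cost_first = shortlist({"price": 3, "timeline": 1, "sla": 1})
speed_first = shortlist({"price": 1, "timeline": 3, "sla": 1})
print(cost_first)   # ['Vendor A', 'Vendor C']
print(speed_first)  # ['Vendor B', 'Vendor C']
```

The proposals are identical in both runs; only the weights change, and so does the top pick. Stating which criteria matter most keeps that choice in your hands.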

Popular use cases - Claude Cowork Product Guide | Claude by Anthropic