Product overview

Claude Cowork is where work gets done. It meets your work where it already lives: local files and folders, connected cloud apps like Slack and Google Drive, and the browser via Claude in Chrome. Claude can also work across Excel, PowerPoint, and Word, carrying context from one app to the next so that an analysis and the deck that presents it come together in a single session.

Key capabilities

  • Local file access. Read from and write to files on your machine directly. No uploading, no downloading, no copying things into a chat window.
  • Sub-agents. Break large tasks into pieces and run those pieces in parallel to streamline the work.
  • Real deliverables. Produce Excel files with working formulas, PowerPoint decks, and formatted documents you can hand off without reformatting. Spreadsheets and slides can be opened and refined further in Claude for Excel and Claude for PowerPoint.
  • Long-running work. Let a task run for as long as it takes. Keep the app open and come back to the finished result.
  • Scheduled tasks. Save a task once and run it on demand, or set it to run on a cadence: every Monday morning, every quarter close, every Friday at five.
  • Projects. Group related tasks into their own workspace with files, context, instructions, and memory that persist across sessions.

Claude product matrix: when to use what

| Surface | Best for | Primary users | Where it runs | Example task |
| --- | --- | --- | --- | --- |
| Chat | Conversational drafting, research, and analysis in a chat interface | Anyone | Browser, desktop, mobile | "Summarize this report and draft a response." |
| Claude Code | Agentic coding inside a repo: building, refactoring, testing | Developers | Terminal, IDE | "Refactor this module and run the tests." |
| Claude Cowork | Cross-app knowledge work that touches files and multiple tools | Knowledge workers (analysts, PMs, operators, researchers, marketers, lawyers) | Claude desktop app | "Read the five vendor PDFs in my Downloads folder, compare them on price and SLAs, and put the result in a spreadsheet." |

Product overview - Claude Cowork Product Guide | Claude by Anthropic