Upleveling your work with Claude Cowork
A weekly update takes ninety minutes, and eighty of them are spent finding things. Meeting prep means opening the invite, the last three docs the attendees touched, and whatever Slack channel the project lives in. Catching up after a day off is its own half-day project. None of this is the work you were hired to do, but it's where the day goes.
Claude Cowork shifts the balance. Once it's reading your folders and connected to your apps, the gathering stops being your job: it's already done by the time you sit down. Your mornings open up. The recurring work that never justified its own tool (Friday updates, Monday catch-ups, meeting prep, inbox triage) happens in the background. And the work that needs you gets the version of you that hasn't already spent four hours hunting for context.
Start with one real task this week. Hand it to Claude Cowork and see what comes back. The habits in this guide compound from there.
What will you create?
Additional resources
- Get started with Claude Cowork: A step-by-step setup guide covering how to switch into Claude Cowork, assign tasks, and use core features like projects, scheduled tasks, and professional outputs.
- Let Claude use your computer in Claude Cowork: How computer use works in Claude Cowork, including per-app permissions, blocked sensitive apps, safeguards, and which workflows to avoid.
- Introduction to Claude Cowork: A hands-on course covering the Claude Cowork task loop, plugins and skills, file and research workflows, and how to steer multi-step work responsibly.
- Use Claude Cowork safely: Safety guidance for Claude Cowork's agentic capabilities, including prompt injection defenses, scheduled task precautions, file access best practices, and recommendations for sensitive workflows.