2 min read

What is Claude Cowork?

Most AI tools are conversational. You ask a question in a chat window and get an answer back, but the work of turning that answer into something usable (a deck, a doc, a spreadsheet, a sent email) is still yours.

Claude Cowork is built for the work, not just the answer. It's a version of Claude that reads and writes files on your computer, uses your connected work apps, and runs multi-step tasks on your behalf. You describe an outcome ("build me a quarterly planning deck," "compare these five vendor proposals"), and Claude plans the steps, executes them, and delivers a tangible result in your files and tools.

In practice, this looks like:

  • Hours back in your week, because Claude handles the context-gathering and tedious work you'd usually skip or put off.
  • Decisions grounded in everything relevant, not just the three tabs you happened to have open.
  • Polished output you can trust, with citations back to the real files and messages instead of plausible-sounding text assembled from nothing.
  • A shorter distance between "I need to do this" and "it's done," especially for the recurring work (weekly updates, meeting prep, catch-ups, triage) that never quite justifies its own tool.

This guide is for analysts, PMs, operators, researchers, marketers, recruiters, and anyone else whose day is spent moving information between systems. By the end, you'll have a working understanding of Claude Cowork, six workflows to try today, and pointers for going deeper.